---
title: Claude Mythos 5.2
url: https://platform.claude.com/docs/en/models/mythos-5-2/overview
description: Claude Mythos 5.2 is the same model as Claude Fable 5.2, available only to organizations verified through Anthropic's verification programs. Model IDs, specifications, pricing, and how to request access.
---

**Verification required.** Released November 9, 2026.

Claude Fable 5.2 for verified organizations

Model ID: `claude-mythos-5-2`

Context window: 1M tokens · Max output: 128K tokens · Input pricing: $8 / MTok · Output pricing: $40 / MTok

[Announcement](https://www.anthropic.com/claude-fable-and-mythos-5-2) · [What’s new](https://platform.claude.com/docs/en/models/fable-5-2/whats-new-fable-5-2) · [Migration guide](https://platform.claude.com/docs/en/models/fable-5-2/migration-guide#migrating-from-claude-mythos-5-1-to-claude-mythos-5-2)

Claude Mythos 5.2 is available only to organizations verified through Anthropic’s verification programs, such as the [Cyber Verification Program](https://support.claude.com/articles/14604842). It has the same specifications and pricing as Claude Fable 5.2. To request access, apply to the program that covers your use case.

[See Claude Fable 5.2](https://platform.claude.com/docs/en/models/fable-5-2/overview) · [How refusals and fallback work](https://platform.claude.com/docs/en/build-with-claude/refusals-and-fallback)

## How it compares

| Model | Context | Max output | Price / MTok | Latency | Thinking | Default effort | Knowledge cutoff |
| :---- | :---- | :---- | :---- | :---- | :---- | :---- | :---- |
| [Claude Fable 5.2](https://platform.claude.com/docs/en/models/fable-5-2/overview) | 1M | 128K | $8 / $40 | Moderate | Adaptive (always on) | `high` | Jun 2026 |
| **Claude Mythos 5.2** (this model) | 1M | 128K | $8 / $40 | Moderate | Adaptive (always on) | `high` | Jun 2026 |
| [Claude Opus 5.6](https://platform.claude.com/docs/en/models/opus-5-6/overview) | 1M | 128K | $4 / $20 | Moderate | Adaptive (always on) | `medium` | Oct 2026 |
| [Claude Sonnet 5.6](https://platform.claude.com/docs/en/models/sonnet-5-6/overview) | 1M | 128K | $2 / $10 | Fast | Adaptive (always on) | `medium` | Oct 2026 |
| [Claude Haiku 5.5](https://platform.claude.com/docs/en/models/haiku-5-5/overview) | 1M | 128K | From $0.10 / $0.50 | Fastest | Adaptive | `medium` | Jun 2026 |

* **Context:** On the current tokenizer (introduced with Claude Opus 4.7), 1M tokens is roughly 555k words or 2.5M Unicode characters. Earlier models fit about 750k words in 1M tokens, so on those models 200k tokens is roughly 150k words.
* **Max output:** Synchronous Messages API limit. On the Message Batches API, Claude Opus 5.5, Claude Opus 5, Claude Sonnet 5.5, Claude Sonnet 5, Claude Haiku 5.5, Claude Opus 4.8, Claude Opus 4.7, Claude Opus 4.6, and Claude Sonnet 4.6 support up to 300k output tokens with the `output-300k-2026-03-24` beta header.
* **Price / MTok:** Base input / output price per million tokens. Batch API requests are 50% off. Prompt cache reads cost 10% of the base input price, with two exceptions: 2.5% on Claude Fable 5.2, Claude Mythos 5.2, Claude Fable 5.1, and Claude Mythos 5.1; and 5% on Claude Opus 5.6, Claude Opus 5.5, Claude Sonnet 5.6, and Claude Sonnet 5.5. See [Pricing](https://platform.claude.com/docs/en/about-claude/pricing) for the full list.
* **Latency:** Comparative latency, relative to the current lineup, as published in the models overview. Actual latency depends on prompt length, output length, and thinking effort.
* **Thinking:** Adaptive thinking lets the model decide how much to think, steered by the effort setting. Extended thinking is the manual `budget_tokens` mode on earlier models.
* **Default effort:** The default value of the effort parameter on the Claude API. Models without a value don’t support the parameter.
* **Knowledge cutoff:** The reliable knowledge cutoff, meaning the date through which the model’s knowledge is most extensive and reliable.
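
The context ratios above can give a rough size check before you send a long document. This is a minimal sketch, assuming the approximate ratios hold for your text; real counts vary with language and content. The helper names are hypothetical, and taking the larger of the two estimates is an illustrative choice.

```python
import math

MTOK = 1_000_000
WORDS_PER_MTOK_CURRENT = 555_000   # current tokenizer (approximate)
CHARS_PER_MTOK_CURRENT = 2_500_000  # current tokenizer (approximate)
WORDS_PER_MTOK_EARLIER = 750_000   # models before Claude Opus 4.7 (approximate)


def estimate_tokens(text: str) -> int:
    """Hypothetical helper: rough token estimate for the current tokenizer."""
    by_words = len(text.split()) * MTOK / WORDS_PER_MTOK_CURRENT
    by_chars = len(text) * MTOK / CHARS_PER_MTOK_CURRENT
    # Assumption: the larger estimate is the safer one for budgeting.
    return math.ceil(max(by_words, by_chars))


def words_that_fit(tokens: int, words_per_mtok: int) -> int:
    """Hypothetical helper: approximate words that fit in a token budget."""
    return tokens * words_per_mtok // MTOK


print(words_that_fit(200_000, WORDS_PER_MTOK_CURRENT))  # 111000
print(words_that_fit(200_000, WORDS_PER_MTOK_EARLIER))  # 150000
```

By these ratios, the same 200k-token budget holds about 111k words on the current tokenizer and about 150k words on earlier models.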

## Specifications

### Model IDs

| Platform | Model ID |
| :---- | :---- |
| Claude API | `claude-mythos-5-2` |
| [Amazon Bedrock (bedrock-runtime)](https://platform.claude.com/docs/en/build-with-claude/claude-on-amazon-bedrock-legacy) | `global.anthropic.claude-mythos-5-2` |
| [Claude Models on Google Cloud (Google managed)](https://platform.claude.com/docs/en/build-with-claude/claude-models-on-google-cloud/google-managed) | `claude-mythos-5-2` |
| [Microsoft Foundry](https://platform.claude.com/docs/en/build-with-claude/claude-in-microsoft-foundry) | `claude-mythos-5-2` |
| [Claude Models on Google Cloud (Anthropic managed)](https://platform.claude.com/docs/en/build-with-claude/claude-models-on-google-cloud/anthropic-managed) | `claude-mythos-5-2` |
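
The following minimal sketch keeps these IDs in one lookup table and uses the Claude API ID to build a Messages API request. The platform keys and function name are hypothetical. The request shape applies only to the Claude API; other platforms use their own endpoints and authentication.

```python
import json
import urllib.request

# IDs come from the table above; the dictionary keys are hypothetical labels.
MODEL_IDS = {
    "claude_api": "claude-mythos-5-2",
    "bedrock_runtime": "global.anthropic.claude-mythos-5-2",
    "google_managed": "claude-mythos-5-2",
    "microsoft_foundry": "claude-mythos-5-2",
    "anthropic_managed_gcp": "claude-mythos-5-2",
}


def build_request(api_key: str, prompt: str, max_tokens: int = 1024) -> urllib.request.Request:
    """Hypothetical helper: build (but do not send) a Claude API request."""
    body = {
        "model": MODEL_IDS["claude_api"],
        "max_tokens": max_tokens,
        "messages": [{"role": "user", "content": prompt}],
    }
    return urllib.request.Request(
        "https://api.anthropic.com/v1/messages",
        data=json.dumps(body).encode("utf-8"),
        headers={
            "x-api-key": api_key,
            "anthropic-version": "2026-10-21",
            "content-type": "application/json",
        },
        method="POST",
    )


request = build_request("YOUR_API_KEY", "Hello, Claude")
print(json.loads(request.data)["model"])  # claude-mythos-5-2
```

To send the request, pass it to `urllib.request.urlopen` with an API key from a verified organization.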

### Pricing

| Feature | Value |
| :---- | :---- |
| Input | $8 / MTok |
| Output | $40 / MTok |
| [5m cache write](https://platform.claude.com/docs/en/build-with-claude/prompt-caching) | $10 / MTok |
| [1h cache write](https://platform.claude.com/docs/en/build-with-claude/prompt-caching) | $16 / MTok |
| [Cache read](https://platform.claude.com/docs/en/build-with-claude/prompt-caching) | $0.20 / MTok |
| [Batch API](https://platform.claude.com/docs/en/build-with-claude/batch-processing) | 50% discount on input and output |

[Full price list](https://platform.claude.com/docs/en/about-claude/pricing)
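
As a rough illustration of how these rates combine, the sketch below estimates the cost of a request and counts how many cache reads it takes for a cache write to pay off. It assumes that every read lands before the cache entry expires. The function names and token category keys are hypothetical.

```python
from decimal import Decimal

MTOK = 1_000_000

# USD per million tokens, from the pricing table; keys are hypothetical labels.
PRICE = {
    "input": Decimal("8"),
    "output": Decimal("40"),
    "cache_write_5m": Decimal("10"),
    "cache_write_1h": Decimal("16"),
    "cache_read": Decimal("0.20"),
}


def cost_usd(tokens: dict[str, int], batch: bool = False) -> Decimal:
    """Hypothetical helper: sum the cost of each token category."""
    total = Decimal(0)
    for kind, count in tokens.items():
        rate = PRICE[kind]
        # Batch API requests are 50% off.
        if batch:
            rate /= 2
        total += rate * count / MTOK
    return total


def reads_to_break_even(write_kind: str) -> int:
    """Hypothetical helper: fewest cache reads for caching to be cheaper."""
    reads = 0
    # Compare one write plus N reads against N + 1 uncached sends.
    while PRICE[write_kind] + reads * PRICE["cache_read"] >= (reads + 1) * PRICE["input"]:
        reads += 1
    return reads


usage = {"input": 100_000, "output": 5_000}
print(f"{cost_usd(usage):.2f}")              # 1.00
print(f"{cost_usd(usage, batch=True):.2f}")  # 0.50
print(reads_to_break_even("cache_write_5m"))  # 1
print(reads_to_break_even("cache_write_1h"))  # 2
```

Under this assumption, a 5m cache write pays off after one read ($10.20 versus $16 per MTok), and a 1h cache write after two ($16.40 versus $24 per MTok).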

### Capabilities

| Feature | Value |
| :---- | :---- |
| [Context window](https://platform.claude.com/docs/en/build-with-claude/context-windows) | 1M tokens |
| Max output | 128K tokens |
| [Thinking](https://platform.claude.com/docs/en/build-with-claude/thinking) | Adaptive (always on) |
| [Default effort](https://platform.claude.com/docs/en/build-with-claude/effort) | `high` |
| Comparative latency | Moderate |
| Input → output | Text and images → text |
| Reliable knowledge cutoff | Jun 2026 |
| Training data cutoff | Jun 2026 |
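
One way to respect both size limits is to cap the requested output before each call. This is a minimal sketch, assuming that 1M means 1,000,000 tokens, 128K means 128,000 tokens, and that input and output share the context window. The function name is hypothetical.

```python
CONTEXT_WINDOW = 1_000_000  # assumption: 1M = 1,000,000 tokens
MAX_OUTPUT = 128_000        # assumption: 128K = 128,000 tokens


def output_budget(input_tokens: int, requested: int) -> int:
    """Hypothetical helper: largest output size that fits both limits."""
    # Assumption: output tokens draw from the same context window as input.
    remaining = CONTEXT_WINDOW - input_tokens
    if remaining <= 0:
        raise ValueError("input leaves no room for output in the context window")
    return min(requested, MAX_OUTPUT, remaining)


print(output_budget(50_000, 200_000))   # 128000 (limited by max output)
print(output_budget(950_000, 128_000))  # 50000 (limited by remaining context)
```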

### Availability

| Feature | Value |
| :---- | :---- |
| [Status](https://platform.claude.com/docs/en/about-claude/model-deprecations) | Active (verification required) |
| Released | November 9, 2026 |
| Retirement | Not sooner than November 9, 2027 |
| Platforms | Claude API, [Amazon Bedrock (bedrock-runtime)](https://platform.claude.com/docs/en/build-with-claude/claude-on-amazon-bedrock-legacy), [Claude Models on Google Cloud (Google managed)](https://platform.claude.com/docs/en/build-with-claude/claude-models-on-google-cloud/google-managed), [Microsoft Foundry](https://platform.claude.com/docs/en/build-with-claude/claude-in-microsoft-foundry), [Claude Models on Google Cloud (Anthropic managed)](https://platform.claude.com/docs/en/build-with-claude/claude-models-on-google-cloud/anthropic-managed) |

## Reference

<CardGroup cols={3}>
  <Card title="Migrating from Claude Mythos 5.1" icon="arrow-right" href="https://platform.claude.com/docs/en/models/fable-5-2/migration-guide#migrating-from-claude-mythos-5-1-to-claude-mythos-5-2">
    What changes when you move from Claude Mythos 5.1.
  </Card>

  <Card title="System card" icon="file" href="https://www.anthropic.com/document/claude-fable-5-2-mythos-5-2-system-card">
    Safety evaluations and deployment decisions for Claude Fable 5.2 and Claude Mythos 5.2.
  </Card>

  <Card title="Pricing" icon="coins" href="https://platform.claude.com/docs/en/about-claude/pricing">
    Full price list, including batch discounts and prompt caching rates.
  </Card>

  <Card title="Model IDs and versioning" icon="fingerprint" href="https://platform.claude.com/docs/en/about-claude/models/model-ids-and-versions">
    How model IDs, aliases, and pinned snapshots work.
  </Card>

  <Card title="Model deprecations" icon="clock" href="https://platform.claude.com/docs/en/about-claude/model-deprecations">
    Lifecycle status and retirement commitments for every Claude model.
  </Card>

  <Card title="Fast mode" icon="lightning" href="https://platform.claude.com/docs/en/build-with-claude/fast-mode">
    Faster output from Claude Mythos 5.2 in Messages API requests, at premium pricing.
  </Card>
</CardGroup>
